# Claude Cookbooks

A collection of Jupyter notebooks and Python examples for building with the Claude API.

## Quick Start

```bash
# Install dependencies
uv sync --all-extras

# Install pre-commit hooks
uv run pre-commit install

# Set up API key
cp .env.example .env
# Edit .env and add your ANTHROPIC_API_KEY
```
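
To confirm the key is visible to Python, a notebook can load it along these lines. This is a minimal sketch: `get_api_key` is a hypothetical helper, and it assumes the `dotenv` module comes from the `python-dotenv` package.

```python
import os


def get_api_key(name: str = "ANTHROPIC_API_KEY") -> str:
    """Hypothetical helper: return the API key, or fail with a clear message."""
    try:
        # Assumption: python-dotenv provides this module.
        from dotenv import load_dotenv
    except ImportError:
        pass  # Fall back to variables already exported in the shell.
    else:
        load_dotenv()  # By default, does not override variables that are already set.

    key = os.getenv(name)
    if not key:
        raise RuntimeError(f"{name} is not set; add it to .env")
    return key
```

Failing early on a missing key is usually easier to debug than an authentication error several cells later.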

## Development Commands

```bash
make format        # Format code with ruff
make lint          # Run linting
make check         # Run format-check + lint
make fix           # Auto-fix issues + format
make test          # Run pytest
```

Or directly with uv:

```bash
uv run ruff format .               # Format
uv run ruff check .                # Lint
uv run ruff check --fix .          # Auto-fix
uv run pre-commit run --all-files  # Run all pre-commit hooks
```

## Code Style

- **Line length:** 100 characters
- **Quotes:** Double quotes
- **Formatter:** Ruff

Notebooks have relaxed lint rules for mid-file imports (E402), redefinitions (F811), and argument and variable naming (N803, N806).
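
As a rough illustration, the hypothetical notebook cell below triggers each of the four relaxed rules once. All names in it are made up for the example.

```python
# Hypothetical notebook cell; every name here is illustrative.
point = [3, 4]

import math  # E402: import placed after other code


def norm(X):  # N803: argument name is not lowercase
    Total = sum(v * v for v in X)  # N806: local variable name is not lowercase
    return math.sqrt(Total)


def norm(values):  # F811: redefines `norm` before the first version is used
    return math.hypot(*values)


length = norm(point)
```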

## Git Workflow

**Branch naming:** `<username>/<feature-description>`

**Commit format (conventional commits):**

```
feat(scope): add new feature
fix(scope): fix bug
docs(scope): update documentation
style: lint/format
```
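
Both conventions can be approximated with regular expressions. This sketch accepts the eight commit types listed in `CONTRIBUTING.md`, an optional lowercase scope, and lowercase hyphenated branch descriptions. The helper names are hypothetical and are not part of the repo's hooks.

```python
import re

# The eight types from CONTRIBUTING.md; the scope is optional, as in `style: lint/format`.
COMMIT_RE = re.compile(r"(feat|fix|docs|style|refactor|test|chore|ci)(\([a-z0-9_-]+\))?: \S.*")
# Matches lowercase words joined by hyphens, as in `alice/add-rag-example`.
BRANCH_RE = re.compile(r"[\w.-]+/[a-z0-9]+(-[a-z0-9]+)*")


def is_valid_commit(subject: str) -> bool:
    """Hypothetical helper: check the first line of a commit message."""
    return COMMIT_RE.fullmatch(subject) is not None


def is_valid_branch(name: str) -> bool:
    """Hypothetical helper: check a `<username>/<feature-description>` branch name."""
    return BRANCH_RE.fullmatch(name) is not None
```

For example, `feat(tool_use): add retry example` passes the commit check, while `added stuff` does not.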

## Key Rules

1. **API Keys:** Never commit `.env` files. Call `dotenv.load_dotenv()`, then access keys via `os.environ` or `os.getenv()`.

2. **Dependencies:** Use `uv add <package>` or `uv add --dev <package>`. Never edit `pyproject.toml` directly.

3. **Models:** Use current Claude models. Check platform.claude.com/docs for the latest versions.
   - Opus: `claude-opus-5-5`
   - Sonnet: `claude-sonnet-5-5`
   - Fable: `claude-fable-5-1`
   - Haiku: `claude-haiku-5-5`
   - **Never use dated model IDs** (e.g., `claude-sonnet-4-5-20250929`). Always use the non-dated alias; the only exception is the Bedrock InvokeModel case noted below.
   - **Bedrock model IDs** follow a different format. Use the base Bedrock model ID from the docs:
     - Opus 5.5: `anthropic.claude-opus-5-5`
     - Sonnet 5.5: `anthropic.claude-sonnet-5-5`
     - Fable 5.1: `anthropic.claude-fable-5-1`
     - Haiku 5.5: `anthropic.claude-haiku-5-5`
     - Prepend `global.` for global endpoints (recommended): `global.anthropic.claude-opus-5-5`
     - Note: these IDs are for Bedrock's Messages API endpoint. Integrations that go only through InvokeModel (e.g., `boto3` `invoke_model` or fine-tuning jobs) use the dated form instead, such as `anthropic.claude-haiku-4-5-20251001-v1:0`.

4. **Notebooks:**
   - Keep outputs in notebooks (they are intentional and serve as the demonstration)
   - Cover one concept per notebook
   - Test that notebooks run top to bottom without errors

5. **Quality checks:** Run `make check` before committing. Pre-commit hooks validate formatting and notebook structure.
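
Parts of the model and notebook rules can be expressed as code. This is a rough sketch, not the logic behind `/model-check` or the pre-commit hooks: the helper names are hypothetical, it assumes a dated ID ends in an eight-digit date, and it assumes notebooks use the nbformat 4 JSON layout.

```python
import re

# Assumption: a dated ID ends in an eight-digit date. IDs prefixed with "anthropic."
# are skipped because Bedrock InvokeModel integrations use the dated form.
DATED_ID_RE = re.compile(r"(?<!anthropic\.)\bclaude-[a-z0-9-]+-\d{8}\b")


def bedrock_id(alias: str, global_endpoint: bool = True) -> str:
    """Hypothetical helper: build a Bedrock Messages API model ID from an alias."""
    base = f"anthropic.{alias}"
    return f"global.{base}" if global_endpoint else base


def check_notebook(notebook: dict) -> list[str]:
    """Hypothetical helper: list rule violations in a parsed .ipynb file."""
    problems = []
    counts = []
    for cell in notebook["cells"]:
        # nbformat 4 stores source as a string or a list of strings; join handles both.
        source = "".join(cell["source"])
        problems += [f"dated model ID: {m}" for m in DATED_ID_RE.findall(source)]
        if cell["cell_type"] == "code" and source.strip():
            counts.append(cell.get("execution_count"))
            if any(out.get("output_type") == "error" for out in cell.get("outputs", [])):
                problems.append("cell has an error output")

    # A fresh top-to-bottom run numbers non-empty code cells 1, 2, 3, and so on.
    if counts != list(range(1, len(counts) + 1)):
        problems.append("cells were not run in order from a fresh kernel")
    return problems
```

Pass the result of `json.load` on an `.ipynb` file to `check_notebook`. Because it only inspects saved metadata and outputs, it is a heuristic and does not replace running the notebook.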

## Slash Commands

These commands are available in Claude Code and CI:

- `/notebook-review` - Review notebook quality
- `/model-check` - Validate Claude model references
- `/link-review` - Check links in changed files

## Project Structure

```
capabilities/      # Core Claude capabilities (RAG, classification, etc.)
evals/             # Model evaluation patterns and benchmarks
skills/            # Advanced skill-based notebooks
tool_use/          # Tool use and integration patterns
multimodal/        # Vision and image processing
misc/              # Batch processing, caching, utilities
third_party/       # Pinecone, Voyage, LlamaIndex integrations
extended_thinking/ # Extended reasoning patterns
scripts/           # Validation scripts
.claude/           # Claude Code commands and skills
```

## Adding a New Cookbook

1. Create the notebook in the appropriate directory
2. Add an entry to `registry.yaml` with title, description, path, authors, and categories
3. Add author info to `authors.yaml` if the author is a new contributor
4. Run the quality checks and submit a PR
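
Steps 1 through 3 can be sanity-checked with something like the sketch below. Each registry entry parses to a mapping with those five keys plus `date`, `path` is relative to the repo root, and `authors` lists GitHub usernames defined in `authors.yaml`. `check_entry` is a hypothetical helper.

```python
from pathlib import Path

# The field names listed in step 2, plus `date`.
REQUIRED_FIELDS = ("title", "description", "path", "authors", "date", "categories")


def check_entry(entry: dict, known_authors: set[str], root: Path) -> list[str]:
    """Hypothetical helper: list problems with one parsed registry entry."""
    problems = [f"missing field: {field}" for field in REQUIRED_FIELDS if not entry.get(field)]

    # `path` is relative to the repository root.
    path = entry.get("path")
    if path and not (root / path).is_file():
        problems.append(f"notebook not found: {path}")

    # `authors` is a list of GitHub usernames that also appear as keys in authors.yaml.
    for author in entry.get("authors") or []:
        if author not in known_authors:
            problems.append(f"unknown author: {author}")
    return problems
```

An empty list means the entry is complete, the notebook exists, and every author is known.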
