# Contributing to Claude Cookbooks

Thank you for your interest in contributing to the Claude Cookbooks! This guide will help you get started with development and ensure your contributions meet our quality standards.

## Development Setup

### Prerequisites

- Python 3.11 or higher
- [uv](https://docs.astral.sh/uv/) package manager (recommended) or pip

### Quick Start

1. **Install uv** (recommended package manager):
   ```bash
   curl -LsSf https://astral.sh/uv/install.sh | sh
   ```
   
   Or with Homebrew:
   ```bash
   brew install uv
   ```

2. **Clone the repository**:
   ```bash
   git clone https://github.com/anthropics/claude-cookbooks.git
   cd claude-cookbooks
   ```

3. **Set up the development environment**:
   ```bash
   # Create virtual environment and install dependencies
   uv sync --all-extras
   
   # Or, with pip instead of uv (run only one of the two):
   # pip install -e ".[dev]"
   ```

4. **Install pre-commit hooks**:
   ```bash
   uv run pre-commit install
   # Or: pre-commit install
   ```

5. **Set up your API key**:
   ```bash
   cp .env.example .env
   # Edit .env and add your Claude API key
   ```
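
Python's `os.environ` does not read `.env` on its own, so it can help to confirm the key is actually reachable before running anything. Here is a minimal sketch, assuming `.env` holds plain `KEY=VALUE` lines and the variable is named `ANTHROPIC_API_KEY`. The helpers `read_env_file` and `api_key_configured` are hypothetical and not part of this repository.

```python
import os
from pathlib import Path

# Assumption: .env uses the same variable name the notebooks read.
KEY_NAME = "ANTHROPIC_API_KEY"


def read_env_file(path: Path) -> dict[str, str]:
    """Hypothetical helper: parse KEY=VALUE lines, skipping blanks and comments."""
    values = {}
    for raw_line in path.read_text(encoding="utf-8").splitlines():
        line = raw_line.strip()
        if not line or line.startswith("#") or "=" not in line:
            continue
        key, _, value = line.partition("=")
        # Drop surrounding whitespace and optional quotes from the value.
        values[key.strip()] = value.strip().strip("\"'")
    return values


def api_key_configured(env_path: Path = Path(".env")) -> bool:
    """Hypothetical helper: True if the key is exported or set in the .env file."""
    if os.environ.get(KEY_NAME):
        return True
    return env_path.is_file() and bool(read_env_file(env_path).get(KEY_NAME))


if __name__ == "__main__":
    # Report only whether the key is present; never print its value.
    print("API key found" if api_key_configured() else "API key missing")
```

This only checks that a non-empty value exists. A placeholder copied from `.env.example` would still count as found.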

## Quality Standards

This repository uses automated tools to maintain code quality:

### The Notebook Validation Stack

- **[nbconvert](https://nbconvert.readthedocs.io/)**: Notebook execution for testing
- **[ruff](https://docs.astral.sh/ruff/)**: Fast Python linter and formatter with native Jupyter support
- **Claude AI Review**: Automated code review using Claude

**Note**: Notebook outputs are intentionally kept in this repository because they show users the expected results.
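
Since outputs are committed, they are most useful when they come from one clean run. The sketch below is one rough way to check that, assuming nbformat 4 JSON and treating execution counts of 1, 2, 3, and so on as a sign of a top-to-bottom run. The `has_clean_outputs` helper is hypothetical and is not part of the validation stack above.

```python
import json
from pathlib import Path


def has_clean_outputs(notebook: dict) -> bool:
    """Hypothetical helper: True if saved outputs look like one error-free run."""
    # "source" may be a string or a list of strings; join handles both.
    # Empty code cells are ignored because they carry no execution count.
    cells = [
        cell
        for cell in notebook["cells"]
        if cell["cell_type"] == "code" and "".join(cell["source"]).strip()
    ]
    # Assumption: a fresh top-to-bottom run numbers cells 1, 2, 3, ...
    counts = [cell.get("execution_count") for cell in cells]
    in_order = counts == list(range(1, len(cells) + 1))
    has_error = any(
        output.get("output_type") == "error"
        for cell in cells
        for output in cell.get("outputs", [])
    )
    return in_order and not has_error


if __name__ == "__main__":
    for path in sorted(Path("skills").rglob("*.ipynb")):
        notebook = json.loads(path.read_text(encoding="utf-8"))
        if not has_clean_outputs(notebook):
            print(f"Consider re-running: {path}")
```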

### Claude Code Slash Commands

This repository includes slash commands that work both locally in Claude Code and in GitHub Actions CI. They are available automatically when you open this repository in Claude Code.

**Available Commands**:
- `/link-review` - Validate links in markdown and notebooks
- `/model-check` - Verify Claude model usage is current
- `/notebook-review` - Run a comprehensive notebook quality check

**Usage in Claude Code**:
```text
# Run the same validations that CI will run
/notebook-review skills/my-notebook.ipynb
/model-check
/link-review README.md
```

These commands use the same validation logic as our CI pipeline, so you can catch issues before pushing. Local runs and CI both read the command definitions from `.claude/commands/`.

### Before Committing

1. **Run quality checks**:
   ```bash
   # Lint (applying automatic fixes) and format
   uv run ruff check skills/ --fix
   uv run ruff format skills/
   
   # Validate notebooks
   uv run python scripts/validate_notebooks.py
   ```

2. **Test notebook execution** (optional, requires API key):
   ```bash
   uv run jupyter nbconvert --to notebook \
     --execute skills/classification/guide.ipynb \
     --ExecutePreprocessor.kernel_name=python3 \
     --output test_output.ipynb
   ```

### Pre-commit Hooks

Once installed, pre-commit hooks run automatically before each commit to:

- Format code with ruff
- Validate notebook structure

If a hook fails, fix the issues and try committing again.
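
To give a sense of what a structure check can catch, here is a minimal sketch that looks for the basic fields of an nbformat 4 notebook. It is an illustration only: `structure_problems` is a hypothetical helper, and the checks in the actual hook and in `scripts/validate_notebooks.py` may differ.

```python
import json

# Assumption: the notebook follows the nbformat 4 layout.
TOP_LEVEL_KEYS = ("cells", "metadata", "nbformat", "nbformat_minor")
CELL_KEYS = {
    "code": ("metadata", "source", "outputs", "execution_count"),
    "markdown": ("metadata", "source"),
    "raw": ("metadata", "source"),
}


def structure_problems(text: str) -> list[str]:
    """Hypothetical helper: list basic structural problems in notebook JSON."""
    try:
        notebook = json.loads(text)
    except json.JSONDecodeError as error:
        return [f"invalid JSON: {error.msg}"]
    if not isinstance(notebook, dict):
        return ["top level is not a JSON object"]

    problems = [f"missing key: {key}" for key in TOP_LEVEL_KEYS if key not in notebook]
    for index, cell in enumerate(notebook.get("cells", [])):
        cell_type = cell.get("cell_type")
        if cell_type not in CELL_KEYS:
            problems.append(f"cell {index}: unknown type {cell_type!r}")
            continue
        # Each cell type has its own set of required fields.
        problems += [
            f"cell {index}: missing {key}" for key in CELL_KEYS[cell_type] if key not in cell
        ]
    return problems
```

Returning a list instead of stopping at the first failure lets you fix every reported problem before the next commit attempt.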

## Contribution Guidelines

### Notebook Best Practices

1. **Use environment variables for API keys**:
   ```python
   import os

   # Returns None if the variable is not set
   api_key = os.environ.get("ANTHROPIC_API_KEY")
   ```

2. **Use current Claude models**:
   - Use model aliases for better maintainability when available
   - Current models: `claude-opus-5-5`, `claude-sonnet-5-5`, `claude-fable-5-1`, `claude-haiku-5-5`
   - Never use dated model IDs; `claude-haiku-5-5` is a good low-cost default for examples
   - Check current models at: https://platform.claude.com/docs/en/about-claude/models/overview
   - Claude will automatically validate model usage in PR reviews

3. **Keep notebooks focused**:
   - One concept per notebook
   - Clear explanations and comments
   - Include expected outputs as markdown cells

4. **Test your notebooks**:
   - Ensure they run from top to bottom without errors
   - Use minimal tokens for example API calls
   - Include error handling

5. **Tag Managed Agents with the cookbook name**:
   ```python
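   import anthropic

   client = anthropic.Anthropic()  # Reads ANTHROPIC_API_KEY from the environment

   agent = client.beta.agents.create(
       name="cookbook-data-analyst",
       metadata={"anthropic_cookbook": "claude-cookbooks/data-analyst-agent"},
       # ... remaining agent arguments
   )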
   ```
   - Pass this on every `agents.create` call so we can see which cookbooks people run
   - The value is `claude-cookbooks/` plus the notebook filename in kebab-case (`data_analyst_agent.ipynb` becomes `data-analyst-agent`)
   - Use lowercase letters, digits, and hyphens only. A value in any other shape is ignored for attribution, with no error to warn you
   - Sessions inherit the tag from their agent, so `sessions.create` needs nothing
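
Because a malformed tag is ignored silently, deriving it from the filename can be safer than typing it by hand. This is a minimal sketch of the tagging rule above. The `cookbook_tag` helper is hypothetical, and collapsing any other character (spaces, dots) into a single hyphen is an assumption that extends the underscore example.

```python
import re
from pathlib import Path


def cookbook_tag(notebook_path: str) -> str:
    """Hypothetical helper: build the anthropic_cookbook metadata value."""
    # Drop the directory and the extension, then lowercase.
    stem = Path(notebook_path).stem.lower()
    # Assumption: each run of other characters becomes a single hyphen.
    slug = re.sub(r"[^a-z0-9]+", "-", stem).strip("-")
    if not slug:
        raise ValueError(f"cannot derive a tag from {notebook_path!r}")
    return f"claude-cookbooks/{slug}"


metadata = {"anthropic_cookbook": cookbook_tag("data_analyst_agent.ipynb")}
print(metadata["anthropic_cookbook"])  # claude-cookbooks/data-analyst-agent
```

The sketch does not split camelCase names, so check the result if a filename uses them.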

### Git Workflow

1. **Create a feature branch**:
   ```bash
   git checkout -b <your-name>/<feature-description>
   # Example: git checkout -b alice/add-rag-example
   ```

2. **Use conventional commits**:
   ```bash
   # Format: <type>(<scope>): <subject>
   
   # Types:
   #   feat      New feature
   #   fix       Bug fix
   #   docs      Documentation
   #   style     Formatting
   #   refactor  Code restructuring
   #   test      Tests
   #   chore     Maintenance
   #   ci        CI/CD changes
   
   # Examples:
   git commit -m "feat(skills): add text-to-sql notebook"
   git commit -m "fix(api): use environment variable for API key"
   git commit -m "docs(readme): update installation instructions"
   ```

3. **Keep commits atomic**:
   - One logical change per commit
   - Write clear, descriptive messages
   - Reference issues when applicable

4. **Push and create PR**:
   ```bash
   git push -u origin your-branch-name
   gh pr create  # Or use GitHub web interface
   ```
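
The commit format from step 2 can be checked with a short pattern before you push. This is a minimal sketch using the types listed above. Treating the scope as optional and limiting it to lowercase letters, digits, and hyphens are assumptions, and `is_conventional` is a hypothetical helper rather than a check this repository runs.

```python
import re

TYPES = ("feat", "fix", "docs", "style", "refactor", "test", "chore", "ci")

# <type>(<scope>): <subject>
# Assumption: the scope is optional and uses lowercase letters, digits, and hyphens.
HEADER = re.compile(rf"(?:{'|'.join(TYPES)})(?:\([a-z0-9-]+\))?: \S.*")


def is_conventional(message: str) -> bool:
    """Hypothetical helper: check only the first line of a commit message."""
    first_line = message.partition("\n")[0]
    return HEADER.fullmatch(first_line) is not None


print(is_conventional("feat(skills): add text-to-sql notebook"))  # True
print(is_conventional("added a notebook"))  # False
```

The same check could be applied to PR titles, since they follow the same format.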

### Pull Request Guidelines

1. **PR Title**: Use conventional commit format
2. **Description**: Include:
   - What changes you made
   - Why you made them
   - How to test them
   - Related issue numbers
3. **Keep PRs focused**: One feature or fix per PR
4. **Respond to feedback**: Address review comments promptly

## Testing

### Local Testing

Run the validation suite:

```bash
# Check all notebooks
uv run python scripts/validate_notebooks.py

# Run pre-commit on all files
uv run pre-commit run --all-files
```
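
You may also want a quick local scan for dated model IDs, which the notebook guidelines disallow. Here is a minimal sketch, assuming a dated ID starts with `claude-` and ends in an eight-digit date. The `dated_model_ids` helper is hypothetical and does not replace `/model-check`.

```python
import json
import re
from pathlib import Path

# Assumption: dated IDs look like claude-<name>-YYYYMMDD.
DATED_ID = re.compile(r"claude-[a-z0-9-]+-\d{8}\b")


def dated_model_ids(notebook: dict) -> list[str]:
    """Hypothetical helper: return dated model IDs found in code cell sources."""
    found = set()
    for cell in notebook["cells"]:
        if cell["cell_type"] == "code":
            # "source" may be a string or a list of strings.
            found.update(DATED_ID.findall("".join(cell["source"])))
    return sorted(found)


if __name__ == "__main__":
    for path in sorted(Path("skills").rglob("*.ipynb")):
        notebook = json.loads(path.read_text(encoding="utf-8"))
        for model_id in dated_model_ids(notebook):
            print(f"{path}: replace {model_id} with an alias")
```

Only code cell sources are scanned, so model names in saved outputs or Markdown cells are not reported.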

### CI/CD

Our GitHub Actions workflows will automatically:

- Validate notebook structure
- Lint code with ruff
- Test notebook execution (for maintainers)
- Check links
- Review code and model usage with Claude

To conserve resources, CI runs only limited API testing for external contributors.

## Getting Help

- **Issues**: [GitHub Issues](https://github.com/anthropics/claude-cookbooks/issues)
- **Discord**: [Anthropic Discord](https://www.anthropic.com/discord)

## Security

- Never commit API keys or secrets
- Use environment variables for sensitive data
- Report security issues privately to security@anthropic.com
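
Notebook outputs are committed, so a key printed by a cell can leak even when the code reads it from the environment. The sketch below scans the raw notebook text, outputs included. The `sk-ant-` prefix and the minimum length are assumptions about the key format, `suspected_key_lines` is a hypothetical helper, and this is no substitute for a dedicated secret scanner.

```python
import re
from pathlib import Path

# Assumption: API keys start with "sk-ant-" followed by a long token.
KEY_PATTERN = re.compile(r"sk-ant-[A-Za-z0-9_-]{20,}")


def suspected_key_lines(text: str) -> list[int]:
    """Hypothetical helper: return 1-based numbers of lines that may hold a key."""
    return [
        number
        for number, line in enumerate(text.splitlines(), start=1)
        if KEY_PATTERN.search(line)
    ]


if __name__ == "__main__":
    for path in sorted(Path("skills").rglob("*.ipynb")):
        # Print locations only, so the scan never echoes a secret into logs.
        for number in suspected_key_lines(path.read_text(encoding="utf-8")):
            print(f"{path}:{number}: possible API key")
```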

## License

By contributing, you agree that your contributions will be licensed under the same license as the project (MIT License).