# Claude Cookbooks

The Claude Cookbooks provide code and guides that help developers build with Claude, with copyable snippets you can integrate into your own projects.

## Prerequisites

To run the examples in these cookbooks, you'll need a Claude API key ([sign up for free](https://www.anthropic.com)).

The code examples are primarily written in Python, but the concepts carry over to any programming language that can call the Claude API.
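
To show why the concepts are portable, here is a minimal sketch of a Messages API call built as a plain HTTP request with only the standard library. The `build_request` helper and the `CLAUDE_MODEL` environment variable are hypothetical names used for illustration, and keeping the key in `ANTHROPIC_API_KEY` is an assumption about your setup.

```python
import json
import os
import urllib.request

API_URL = "https://api.anthropic.com/v1/messages"


def build_request(prompt, model, api_key):
    """Hypothetical helper: build (but do not send) a single-turn request."""
    body = {
        "model": model,
        "max_tokens": 256,
        "messages": [{"role": "user", "content": prompt}],
    }
    return urllib.request.Request(
        API_URL,
        data=json.dumps(body).encode("utf-8"),
        headers={
            "x-api-key": api_key,
            "anthropic-version": "2026-10-21",
            "content-type": "application/json",
        },
        method="POST",
    )


# Only send the request when both variables are set (CLAUDE_MODEL is hypothetical).
api_key = os.environ.get("ANTHROPIC_API_KEY")
model = os.environ.get("CLAUDE_MODEL")
if api_key and model:
    request = build_request("Hello, Claude", model, api_key)
    with urllib.request.urlopen(request) as response:
        reply = json.load(response)
    # Print only the text blocks of the reply.
    for block in reply["content"]:
        if block["type"] == "text":
            print(block["text"])
```

Any language with an HTTP client and a JSON library can reproduce the same request.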

If you're new to working with the Claude API, we recommend starting with our [Claude API Fundamentals course](https://github.com/anthropics/courses/tree/master/anthropic_api_fundamentals) to get a solid foundation.

## Explore Further

Looking for more resources on Claude and AI assistants? Check out these links:

- [Anthropic developer documentation](https://docs.claude.com/claude/docs/guide-to-anthropics-prompt-engineering-resources)
- [Anthropic support docs](https://support.anthropic.com)
- [Anthropic Discord community](https://www.anthropic.com/discord)

## Contributing

The Claude Cookbooks thrive on contributions from the developer community. We value your input, whether it's submitting an idea, fixing a typo, adding a new guide, or improving an existing one. By contributing, you help make this resource more valuable for everyone.

To avoid duplicating effort, please review the existing issues and pull requests before contributing.

If you have ideas for new examples or guides, share them on the [issues page](https://github.com/anthropics/anthropic-cookbook/issues).

## Table of Recipes

### Capabilities
- [Classification](https://github.com/anthropics/anthropic-cookbook/tree/main/capabilities/classification): Explore techniques for text and data classification using Claude.
- [Retrieval-augmented generation](https://github.com/anthropics/anthropic-cookbook/tree/main/capabilities/retrieval_augmented_generation): Learn how to enhance Claude's responses with external knowledge.
- [Summarization](https://github.com/anthropics/anthropic-cookbook/tree/main/capabilities/summarization): Discover techniques for effective text summarization with Claude.
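
As a taste of prompt-based classification, the sketch below asks for one label from a fixed set and validates the reply before using it. The label set, the `<label>` tag convention, and both helper functions are hypothetical and are not taken from the linked recipe. The model reply is simulated so the example runs offline.

```python
import re

# Hypothetical label set, chosen for illustration.
LABELS = ("billing", "technical", "other")


def build_prompt(text):
    """Hypothetical helper: ask for exactly one label inside <label> tags."""
    return (
        f"Classify the message as one of: {', '.join(LABELS)}.\n"
        "Put your answer inside <label></label> tags.\n\n"
        f"Message: {text}"
    )


def parse_label(reply):
    """Hypothetical helper: return a known label, or None if the reply has none."""
    match = re.search(r"<label>\s*(.*?)\s*</label>", reply, re.DOTALL)
    label = match.group(1).lower() if match else None
    return label if label in LABELS else None


# Simulated model reply, standing in for a real API response.
print(parse_label("This is about a charge. <label>Billing</label>"))  # prints "billing"
```

Returning `None` for anything outside the label set lets the caller retry or fall back instead of storing an unexpected category.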

### Tool Use and Integration
- [Tool use](https://github.com/anthropics/anthropic-cookbook/tree/main/tool_use): Learn how to integrate Claude with external tools and functions to extend its capabilities.
  - [Customer service agent](https://github.com/anthropics/anthropic-cookbook/blob/main/tool_use/customer_service_agent.ipynb)
  - [Calculator integration](https://github.com/anthropics/anthropic-cookbook/blob/main/tool_use/calculator_tool.ipynb)
  - [SQL queries](https://github.com/anthropics/anthropic-cookbook/blob/main/misc/how_to_make_sql_queries.ipynb)
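
With tool use, you describe a tool with a JSON schema, Claude replies with a `tool_use` block, and your code runs the tool and sends back a `tool_result` block. Here is a minimal sketch of the client side for a calculator. The tool's schema, the `run_tool` helper, and the sample block ID are hypothetical and may differ from the linked notebook.

```python
import operator

OPS = {
    "add": operator.add,
    "subtract": operator.sub,
    "multiply": operator.mul,
    "divide": operator.truediv,
}

# Hypothetical tool definition, passed in the request's "tools" list.
CALCULATOR_TOOL = {
    "name": "calculator",
    "description": "Apply one arithmetic operation to two numbers.",
    "input_schema": {
        "type": "object",
        "properties": {
            "op": {"type": "string", "enum": list(OPS)},
            "a": {"type": "number"},
            "b": {"type": "number"},
        },
        "required": ["op", "a", "b"],
    },
}


def run_tool(block):
    """Hypothetical helper: turn a tool_use block into a tool_result block."""
    result = {"type": "tool_result", "tool_use_id": block["id"]}
    args = block["input"]
    try:
        result["content"] = str(OPS[args["op"]](args["a"], args["b"]))
    except (KeyError, ZeroDivisionError) as err:
        # Report the failure back so the model can correct its call.
        result["content"] = f"Error: {err!r}"
        result["is_error"] = True
    return result


# Simulated tool_use block, standing in for a real API response.
call = {
    "type": "tool_use",
    "id": "example_id",
    "name": "calculator",
    "input": {"op": "multiply", "a": 6, "b": 7},
}
print(run_tool(call)["content"])  # prints "42"
```

A fixed table of operations avoids passing model-generated text to `eval`.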

### Third-Party Integrations
- [Retrieval-augmented generation](https://github.com/anthropics/anthropic-cookbook/tree/main/third_party): Supplement Claude's knowledge with external data sources.
  - [Vector databases (Pinecone)](https://github.com/anthropics/anthropic-cookbook/blob/main/third_party/Pinecone/rag_using_pinecone.ipynb)
  - [Web pages](https://github.com/anthropics/anthropic-cookbook/blob/main/misc/read_web_pages_with_haiku.ipynb)
- [Embeddings with Voyage AI](https://github.com/anthropics/anthropic-cookbook/blob/main/third_party/VoyageAI/how_to_create_embeddings.md)
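
Embeddings and vector databases support the retrieval step: find the documents whose vectors are closest to the query vector, then pass their text to Claude. The sketch below uses brute-force cosine similarity in place of a service such as Pinecone. The document titles, the three-dimensional vectors, and both helpers are made up for illustration; real vectors would come from an embedding model.

```python
import math


def cosine(u, v):
    """Cosine similarity of two non-zero vectors of equal length."""
    dot = sum(a * b for a, b in zip(u, v))
    norm_u = math.sqrt(sum(a * a for a in u))
    norm_v = math.sqrt(sum(b * b for b in v))
    return dot / (norm_u * norm_v)


def top_k(query, index, k):
    """Hypothetical helper: return the k titles most similar to the query."""
    ranked = sorted(index, key=lambda title: cosine(query, index[title]), reverse=True)
    return ranked[:k]


# Toy vectors (assumption), not real embeddings.
index = {
    "Refund policy": [0.9, 0.1, 0.0],
    "Shipping times": [0.1, 0.9, 0.1],
    "Warranty terms": [0.7, 0.2, 0.3],
}
query = [1.0, 0.0, 0.1]

print(top_k(query, index, k=2))  # ['Refund policy', 'Warranty terms']
```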

### Multimodal Capabilities
- [Vision with Claude](https://github.com/anthropics/anthropic-cookbook/tree/main/multimodal): Use images, charts, and forms as input to Claude.
  - [Getting started with images](https://github.com/anthropics/anthropic-cookbook/blob/main/multimodal/getting_started_with_vision.ipynb)
  - [Best practices for vision](https://github.com/anthropics/anthropic-cookbook/blob/main/multimodal/best_practices_for_vision.ipynb)
  - [Interpreting charts and graphs](https://github.com/anthropics/anthropic-cookbook/blob/main/multimodal/reading_charts_graphs_powerpoints.ipynb)
  - [Extracting content from forms](https://github.com/anthropics/anthropic-cookbook/blob/main/multimodal/how_to_transcribe_text.ipynb)
- [Generate images with Claude](https://github.com/anthropics/anthropic-cookbook/blob/main/misc/illustrated_responses.ipynb): Use Claude with Stable Diffusion for image generation.
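
One way to send an image to Claude is as a base64-encoded content block alongside a text prompt. Here is a minimal sketch that builds such a message; the `image_message` helper, the placeholder bytes, and the `chart.png` filename are hypothetical, so confirm the block format and supported media types in the current vision documentation.

```python
import base64


def image_message(image_bytes, media_type, question):
    """Hypothetical helper: pair one image with a question in a user message."""
    return {
        "role": "user",
        "content": [
            {
                "type": "image",
                "source": {
                    "type": "base64",
                    "media_type": media_type,
                    # JSON cannot carry raw bytes, so encode them as base64 text.
                    "data": base64.b64encode(image_bytes).decode("ascii"),
                },
            },
            {"type": "text", "text": question},
        ],
    }


# Placeholder bytes; in practice, read a real file such as chart.png in binary mode.
message = image_message(b"placeholder", "image/png", "What trend does this chart show?")
print([block["type"] for block in message["content"]])  # ['image', 'text']
```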

### Advanced Techniques
- [Sub-agents](https://github.com/anthropics/anthropic-cookbook/blob/main/multimodal/using_sub_agents.ipynb): Learn how to use Haiku as a sub-agent in combination with Opus.
- [Upload PDFs to Claude](https://github.com/anthropics/anthropic-cookbook/blob/main/misc/pdf_upload_summarization.ipynb): Parse and pass PDFs as text to Claude.
- [Automated evaluations](https://github.com/anthropics/anthropic-cookbook/blob/main/misc/building_evals.ipynb): Use Claude to automate the prompt evaluation process.
- [Enable JSON mode](https://github.com/anthropics/anthropic-cookbook/blob/main/misc/how_to_enable_json_mode.ipynb): Ensure consistent JSON output from Claude.
- [Create a moderation filter](https://github.com/anthropics/anthropic-cookbook/blob/main/misc/building_moderation_filter.ipynb): Use Claude to create a content moderation filter for your application.
- [Prompt caching](https://github.com/anthropics/anthropic-cookbook/blob/main/misc/prompt_caching.ipynb): Learn techniques for efficient prompt caching with Claude.
- [Cost optimization](https://github.com/anthropics/anthropic-cookbook/blob/main/cost_optimization/cost_optimization.ipynb): Work through a cost optimization checklist on an agent, measuring pass rate and cost per task to find the Pareto-optimal configuration.
- [Latency optimization](https://github.com/anthropics/anthropic-cookbook/blob/main/latency_optimization/latency_optimization.ipynb): Work through the latency levers on an agent, measuring time to first token, task time, and accuracy to pick the fastest configuration that clears your quality bar.
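
The cost and latency recipes end with two different selection rules: keep the Pareto-optimal configurations (no other configuration is at least as good on both pass rate and cost, and strictly better on one), or pick the fastest configuration that clears a quality bar. A minimal sketch of both follows. The `Config` type, the helpers, and all numbers are placeholders rather than measurements, and pass rate stands in for accuracy.

```python
from typing import NamedTuple


class Config(NamedTuple):
    """Hypothetical record of one agent configuration's results."""
    name: str
    pass_rate: float  # higher is better
    cost: float       # cost per task, lower is better
    seconds: float    # task time, lower is better


def dominates(a, b):
    """True if a is no worse than b on both axes and better on at least one."""
    no_worse = a.pass_rate >= b.pass_rate and a.cost <= b.cost
    better = a.pass_rate > b.pass_rate or a.cost < b.cost
    return no_worse and better


def pareto_front(configs):
    """Keep the configurations that no other configuration dominates."""
    return [c for c in configs if not any(dominates(o, c) for o in configs)]


def fastest_above(configs, bar):
    """Return the fastest configuration meeting the bar, or None if none does."""
    passing = [c for c in configs if c.pass_rate >= bar]
    return min(passing, key=lambda c: c.seconds, default=None)


# Placeholder numbers (assumption), not benchmark results.
configs = [
    Config("A", 0.70, 0.01, 2.0),
    Config("B", 0.85, 0.03, 5.0),
    Config("C", 0.80, 0.04, 3.0),
    Config("D", 0.92, 0.09, 9.0),
]
print([c.name for c in pareto_front(configs)])  # ['A', 'B', 'D']
print(fastest_above(configs, bar=0.80).name)    # C
```

In this toy data, configuration C is dominated by B on cost and pass rate yet wins on speed, so the two rules can select different configurations.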

## Additional Resources

- [Anthropic on AWS](https://github.com/aws-samples/anthropic-on-aws): Explore examples and solutions for using Claude on AWS infrastructure.
- [AWS Samples](https://github.com/aws-samples/): A collection of code samples from AWS that can be adapted for use with Claude. Some samples may need modification to work well with Claude.
